# Apollo Plugin for Claude Code and Cowork

Prospect, enrich leads, and load outreach sequences with [Apollo.io](https://www.apollo.io/), powered by the Apollo MCP Server with **one-click integration**.

---

## 🔌 One-Click MCP Server Integration

This plugin **automatically configures the Apollo MCP Server** when installed. There is no manual server setup and no config file to edit: install the plugin and authenticate with your Apollo account.

---

## ✅ Powerful Skills

This plugin ships with three skills, each chaining multiple Apollo APIs into a complete workflow:

| Skill | What it does |
|---|---|
| `/apollo:enrich-lead` | Takes a name, LinkedIn URL, or email and returns a full contact card with email, phone, company details, and next actions |
| `/apollo:prospect` | Takes a plain-English description of your ideal customer profile (ICP) and returns a ranked table of enriched decision-maker leads |
| `/apollo:sequence-load` | Finds leads, enriches them, and bulk-loads them into an outreach sequence, handling deduplication and enrollment |

### `/apollo:enrich-lead`

Drop in a name, company, LinkedIn URL, or email to get back a complete contact card with email, phone, title, location, company details, and suggested next actions. The skill handles fuzzy lookups (e.g. "CEO of Figma") and falls back to search when no exact match is found.
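
The exact-match-then-search flow can be pictured with a minimal Python sketch. It is not the skill's source: the regexes, `classify`, `enrich_lead`, the stub lookups, and the sample contact are all hypothetical stand-ins for calls the skill makes through the Apollo MCP Server.

```python
import re
from typing import Callable, Optional

# Assumption: simplified patterns for illustration, not Apollo's validation rules.
EMAIL_RE = re.compile(r"^[^@\s]+@[^@\s]+\.[^@\s]+$")
LINKEDIN_RE = re.compile(r"linkedin\.com/in/", re.IGNORECASE)


def classify(query: str) -> str:
    """Guess which kind of identifier the user supplied."""
    query = query.strip()
    if EMAIL_RE.match(query):
        return "email"
    if LINKEDIN_RE.search(query):
        return "linkedin_url"
    return "free_text"


def enrich_lead(
    query: str,
    exact_match: Callable[[str, str], Optional[dict]],
    search: Callable[[str], list],
) -> Optional[dict]:
    """Try an exact match first, then fall back to the top search result."""
    hit = exact_match(classify(query), query)
    if hit is not None:
        return hit
    candidates = search(query)
    return candidates[0] if candidates else None


# Hypothetical in-memory data and stubs standing in for Apollo lookups.
DIRECTORY = {"ada@example.com": {"name": "Ada Example", "title": "CEO"}}


def stub_exact(kind: str, query: str) -> Optional[dict]:
    return DIRECTORY.get(query) if kind == "email" else None


def stub_search(query: str) -> list:
    # Match any contact whose title appears in the free-text query.
    return [c for c in DIRECTORY.values() if c["title"].lower() in query.lower()]


print(enrich_lead("CEO of Example Inc", stub_exact, stub_search)["name"])  # Ada Example
```

An email or LinkedIn URL usually points to one person, while a free-text query may match several, so it is worth checking the result of a fuzzy lookup.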

### `/apollo:prospect`

Describe your ICP in plain English. The pipeline searches for matching companies, bulk-enriches firmographic data, finds decision makers, reveals contact info via bulk enrichment, and returns a ranked lead table with ICP fit scores.
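
To show what ranking by ICP fit can look like, here is a minimal sketch using a simple weighted checklist. The `Lead` fields, the 50/30/20 weights, and the sample leads are hypothetical; the skill's actual scoring may differ.

```python
from dataclasses import dataclass


@dataclass(frozen=True)
class Lead:
    # Hypothetical fields, not Apollo's response schema.
    name: str
    title: str
    industry: str
    headcount: int


def fit_score(lead: Lead, titles: list, industries: set, size: tuple) -> int:
    """Return a 0-100 score; the weights are assumptions for illustration."""
    score = 0
    if any(t.lower() in lead.title.lower() for t in titles):
        score += 50  # title matches a target decision-maker role
    if lead.industry in industries:
        score += 30  # company is in a target industry
    if size[0] <= lead.headcount <= size[1]:
        score += 20  # company size falls inside the target range
    return score


# Example ICP: "VPs of Sales at SaaS companies with 50 to 200 employees".
icp = {"titles": ["VP Sales"], "industries": {"SaaS"}, "size": (50, 200)}
leads = [
    Lead("Lead A", "VP Sales", "SaaS", 120),
    Lead("Lead B", "Sales Engineer", "SaaS", 900),
    Lead("Lead C", "VP Sales", "Retail", 80),
]

# Sort by score, highest first.
ranked = sorted(leads, key=lambda lead: fit_score(lead, **icp), reverse=True)
for lead in ranked:
    print(lead.name, fit_score(lead, **icp))
# Lead A 100
# Lead C 70
# Lead B 30
```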

### `/apollo:sequence-load`

Find people matching your targeting criteria, enrich them, create them as contacts with deduplication, and bulk-add them to an existing Apollo sequence. The skill previews candidates before enrollment and shows a full summary afterward.

---

## 📦 Installation

### Cowork

Click the link below to install in one step:

[Install in Cowork](https://claude.ai/desktop/customize/plugins/new?marketplace=apolloio/apollo-mcp-plugin&plugin=apollo)

Then restart Cowork to ensure the MCP server starts correctly.

### Claude Code

#### 1. Add this plugin's marketplace

In Claude Code, run:

```
/plugin marketplace add apolloio/apollo-mcp-plugin
```

#### 2. Install the plugin

```
/plugin install apollo@apollo-plugin-marketplace
```

#### 3. Restart Claude Code

Restarting ensures the MCP server starts correctly.

---

## 🔑 Authentication

The Apollo MCP Server supports **OAuth**:

1. After installation, run `/mcp` in Claude Code or Cowork
2. Select the **Apollo** server and click **Authenticate**
3. Complete the Apollo.io login in your browser
4. Done: all skills are now ready to use

---

## ⚠️ Apollo Credits

Some operations consume [Apollo credits](https://docs.apollo.io/):

- **People enrichment** (used by all three skills) costs 1 credit per person
- **Bulk enrichment** (`/apollo:prospect`, `/apollo:sequence-load`) costs 1 credit per person in the batch
- The plugin always warns you before consuming credits
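
At 1 credit per person, a rough budget is the total number of people enriched. A minimal sketch, ignoring any other billable operations; `estimate_credits` is a hypothetical helper, not part of the plugin.

```python
CREDITS_PER_PERSON = 1  # rate for both single and bulk people enrichment


def estimate_credits(single_lookups: int, batch_sizes: list) -> int:
    """Estimate enrichment credits (hypothetical helper)."""
    # Bulk enrichment consumes 1 credit per person in the batch.
    return CREDITS_PER_PERSON * (single_lookups + sum(batch_sizes))


# 3 single lookups, one batch of 8, and one batch of 10: 3 + 8 + 10.
print(estimate_credits(3, [8, 10]))  # 21
```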

---

## 🙌 Acknowledgments

- **MCP Server** by [Apollo.io](https://docs.apollo.io/)
- **Plugin Specification** by [Anthropic](https://docs.anthropic.com/)

---

## License

MIT. See [LICENSE](LICENSE) for details.
