---
name: enrich-lead
description: "Instant lead enrichment. Drop a name, company, LinkedIn URL, or email and get the full contact card with email, phone, title, company intel, and next actions."
user-invocable: true
argument-hint: "[name, company, LinkedIn URL, or email]"
---

# Enrich Lead

Turn any identifier into a full contact dossier. The user provides identifying info via "$ARGUMENTS".

## Examples

- `/apollo:enrich-lead Tim Zheng at Apollo`
- `/apollo:enrich-lead https://www.linkedin.com/in/timzheng`
- `/apollo:enrich-lead sarah@stripe.com`
- `/apollo:enrich-lead Jane Smith, VP Engineering, Notion`
- `/apollo:enrich-lead CEO of Figma`

## Step 1 — Parse Input

From "$ARGUMENTS", extract every identifier available:
- First name, last name
- Company name or domain
- LinkedIn URL
- Email address
- Job title (use as a matching hint)

If the input does not identify a specific person (e.g., just "CEO of Figma"), first use `mcp__claude_ai_Apollo_MCP__apollo_mixed_people_api_search` with the relevant title and domain filters to identify the person, then proceed to enrichment.
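
The parsing step can be sketched as follows. This is a minimal illustration, assuming the input follows one of the example shapes listed under Examples; `parse_lead`, `needs_search`, the `title` key, and the regex heuristics are hypothetical and not part of Apollo's tools.

```python
import re

# Assumption: simplified patterns, good enough for typical inputs only.
EMAIL_RE = re.compile(r"[\w.+-]+@[\w-]+(?:\.[\w-]+)+")
LINKEDIN_RE = re.compile(r"https?://(?:[\w-]+\.)?linkedin\.com/in/[^\s,]+")


def parse_lead(text):
    """Hypothetical helper: extract identifiers from free-form input."""
    ids = {}
    # Pull out unambiguous identifiers first and remove them from the text.
    for key, pattern in (("linkedin_url", LINKEDIN_RE), ("email", EMAIL_RE)):
        found = pattern.search(text)
        if found:
            ids[key] = found.group()
            text = text.replace(found.group(), " ")
    text = text.strip(" ,")

    name = ""
    parts = [part.strip() for part in text.split(",") if part.strip()]
    if len(parts) == 3:  # "Name, Title, Company"
        name, ids["title"], ids["organization_name"] = parts
    elif " at " in text:  # "Name at Company"
        name, ids["organization_name"] = text.split(" at ", 1)
    elif " of " in text:  # "Title of Company": no person named
        ids["title"], ids["organization_name"] = text.split(" of ", 1)
    else:
        name = text

    if name:
        first, _, last = name.partition(" ")
        ids["first_name"] = first
        if last:
            ids["last_name"] = last
    return ids


def needs_search(ids):
    """True when nothing in the input points at a specific person."""
    return not any(key in ids for key in ("first_name", "email", "linkedin_url"))
```

Under these assumptions, "CEO of Figma" yields only a title and a company, so it goes through search before enrichment.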

## Step 2 — Enrich the Person

> **Credit warning**: Before calling the match tool, tell the user that enrichment consumes 1 Apollo credit.

Call `mcp__claude_ai_Apollo_MCP__apollo_people_match` with `reveal_personal_emails` set to `true` and all available identifiers:
- `first_name` and `last_name` if the name is known
- `domain` or `organization_name` if the company is known
- `linkedin_url` if a LinkedIn URL is provided
- `email` if an email address is provided

If the match fails, try `mcp__claude_ai_Apollo_MCP__apollo_mixed_people_api_search` with looser filters and present the top 3 candidates. Ask the user to pick one, then re-enrich.
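
One possible shape for the match-then-fallback flow is sketched here. The parameter names come from this step; the `match`, `search`, `choose`, and `notify` callables are hypothetical stand-ins for the two MCP tools and the conversation with the user, and the sketch assumes a failed match returns a falsy value.

```python
MATCH_FIELDS = (
    "first_name", "last_name", "domain",
    "organization_name", "linkedin_url", "email",
)
CREDIT_WARNING = "Enrichment consumes 1 Apollo credit."


def build_match_args(ids):
    """Keep only non-empty identifiers and request personal emails."""
    args = {key: ids[key] for key in MATCH_FIELDS if ids.get(key)}
    args["reveal_personal_emails"] = True
    return args


def enrich_person(ids, match, search, choose, notify):
    """Hypothetical flow: match, else search loosely and let the user pick."""
    notify(CREDIT_WARNING)
    person = match(build_match_args(ids))
    if person:  # Assumption: a failed match is None or empty.
        return person

    # Assumption: `search` applies the looser filters and returns a ranked list.
    candidates = search(ids)[:3]
    if not candidates:
        return None

    picked = choose(candidates)
    notify(CREDIT_WARNING)  # Warn again before the second enrichment call.
    return match(build_match_args(picked))
```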

## Step 3 — Enrich Their Company

Call `mcp__claude_ai_Apollo_MCP__apollo_organizations_enrich` with the person's company domain to pull firmographic context (industry, employee count, revenue, funding, and HQ location) for the contact card.
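
The call needs a bare domain, which might be derived roughly as follows. The `company_domain` helper, the `company_website` and `work_email` keys, the email fallback, and the free-mail list are all illustrative assumptions rather than Apollo response fields.

```python
from urllib.parse import urlparse

# Assumption: a short, non-exhaustive list of personal email providers.
FREE_MAIL = {"gmail.com", "yahoo.com", "outlook.com", "hotmail.com", "icloud.com"}


def company_domain(person):
    """Hypothetical helper: return a bare company domain, or None."""
    website = person.get("company_website") or ""
    if website:
        # urlparse only finds the host when a scheme is present.
        url = website if "://" in website else "https://" + website
        host = urlparse(url).hostname or ""  # hostname is lowercased
        if host.startswith("www."):
            host = host[len("www."):]
        if host:
            return host

    # Fall back to the email domain unless it is a personal provider.
    _, at, domain = (person.get("work_email") or "").rpartition("@")
    domain = domain.lower()
    if at and domain and domain not in FREE_MAIL:
        return domain
    return None
```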

## Step 4 — Present the Contact Card

Format the output exactly like this:

---

**[Full Name]** | [Title]
[Company Name] · [Industry] · [Employee Count] employees

| Field | Detail |
|---|---|
| Email (work) | ... |
| Email (personal) | ... (if revealed) |
| Phone (direct) | ... |
| Phone (mobile) | ... |
| Phone (corporate) | ... |
| Location | City, State, Country |
| LinkedIn | URL |
| Company Domain | ... |
| Company Revenue | Range |
| Company Funding | Total raised |
| Company HQ | Location |

---
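
Filling the card template can be sketched as a small renderer. The row labels come from the template; `render_card`, the dictionary keys, and the "Not available" placeholder for missing values are assumptions for illustration.

```python
# Labels match the template; the keys are hypothetical.
ROWS = [
    ("Email (work)", "work_email"),
    ("Email (personal)", "personal_email"),
    ("Phone (direct)", "direct_phone"),
    ("Phone (mobile)", "mobile_phone"),
    ("Phone (corporate)", "corporate_phone"),
    ("Location", "location"),
    ("LinkedIn", "linkedin_url"),
    ("Company Domain", "domain"),
    ("Company Revenue", "revenue_range"),
    ("Company Funding", "total_funding"),
    ("Company HQ", "hq_location"),
]


def render_card(lead):
    """Hypothetical helper: format merged person and company data as Markdown."""
    def get(key):
        # Assumption: show a placeholder instead of guessing a missing value.
        return str(lead.get(key) or "Not available")

    lines = [
        f"**{get('name')}** | {get('title')}",
        f"{get('company')} · {get('industry')} · {get('employees')} employees",
        "",
        "| Field | Detail |",
        "|---|---|",
    ]
    for label, key in ROWS:
        # Escape pipes so a value cannot split its table cell.
        value = get(key).replace("|", "\\|")
        lines.append(f"| {label} | {value} |")
    return "\n".join(lines)
```

Keeping every row, even when empty, makes it clear which fields the enrichment did not return.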

## Step 5 — Offer Next Actions

Ask the user which action to take:

1. **Save to Apollo** — Create this person as a contact via `mcp__claude_ai_Apollo_MCP__apollo_contacts_create` with `run_dedupe: true`
2. **Add to a sequence** — Ask which sequence, then run the sequence-load flow
3. **Find colleagues** — Search for more people at the same company using `mcp__claude_ai_Apollo_MCP__apollo_mixed_people_api_search` with `q_organization_domains_list` set to this company
4. **Find similar people** — Search for people with the same title/seniority at other companies
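
The menu could map to tool calls roughly as sketched here. `run_dedupe` and `q_organization_domains_list` come from the list; `next_action`, the contact field names, the `person_titles` filter, and the use of the search tool for option 4 are assumptions to check against the tool schemas.

```python
PREFIX = "mcp__claude_ai_Apollo_MCP__"
SEARCH = PREFIX + "apollo_mixed_people_api_search"
# Assumption: contact fields accepted by the create tool.
CONTACT_FIELDS = ("first_name", "last_name", "email", "title", "organization_name")


def next_action(choice, person):
    """Hypothetical helper: return (target, arguments) for a menu choice."""
    if choice == 1:  # Save to Apollo without creating a duplicate contact.
        args = {key: person[key] for key in CONTACT_FIELDS if person.get(key)}
        args["run_dedupe"] = True
        return PREFIX + "apollo_contacts_create", args
    if choice == 2:  # Hand off; the user still has to name the sequence.
        return "sequence-load", {}
    if choice == 3:  # Colleagues share the company domain.
        return SEARCH, {"q_organization_domains_list": [person["domain"]]}
    if choice == 4:  # Assumption: `person_titles` filters by job title.
        return SEARCH, {"person_titles": [person["title"]]}
    raise ValueError(f"unknown choice: {choice}")
```

For option 4, results from the person's own company would still need to be filtered out before presenting them.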
