---
name: prospect
description: "Full ICP-to-leads pipeline. Describe your ideal customer in plain English and get a ranked table of enriched decision-maker leads with emails and phone numbers."
user-invocable: true
argument-hint: "[describe your ideal customer]"
---

# Prospect

Go from an ICP description to a ranked, enriched lead list in one shot. The user describes their ideal customer via "$ARGUMENTS".

## Examples

- `/apollo:prospect VP of Engineering at Series B+ SaaS companies in the US, 200-1000 employees`
- `/apollo:prospect heads of marketing at e-commerce companies in Europe`
- `/apollo:prospect CTOs at fintech startups, 50-500 employees, New York`
- `/apollo:prospect procurement managers at manufacturing companies with 1000+ employees`
- `/apollo:prospect SDR leaders at companies using Salesforce and Outreach`

## Step 1 — Parse the ICP

Extract structured filters from the natural language description in "$ARGUMENTS":

**Company filters:**
- Industry/vertical keywords → `q_organization_keyword_tags`
- Employee count ranges → `organization_num_employees_ranges`
- Company locations → `organization_locations`
- Specific domains → `q_organization_domains_list`

**Person filters:**
- Job titles → `person_titles`
- Seniority levels → `person_seniorities`
- Person locations → `person_locations`

If the ICP is vague, ask 1-2 clarifying questions before proceeding. At minimum, you need a title or role, plus either an industry or a company size.
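
A minimal sketch of how the first example prompt might map onto these filters, with a check for the minimum information needed. The filter names come from the lists above. The `"min,max"` range format and the `"vp"` seniority value are assumptions, and `icp` and `needs_clarification` are hypothetical names.

```python
# One possible parse of:
# "VP of Engineering at Series B+ SaaS companies in the US, 200-1000 employees"
icp = {
    "company": {
        "q_organization_keyword_tags": ["SaaS"],
        "organization_num_employees_ranges": ["200,1000"],  # assumed "min,max" format
        "organization_locations": ["United States"],
    },
    "person": {
        "person_titles": ["VP of Engineering"],
        "person_seniorities": ["vp"],  # assumed seniority value
    },
}


def needs_clarification(parsed: dict) -> bool:
    """Hypothetical helper: True if the ICP lacks a title, or lacks both industry and size."""
    company = parsed.get("company", {})
    person = parsed.get("person", {})
    has_role = bool(person.get("person_titles"))
    has_scope = bool(
        company.get("q_organization_keyword_tags")
        or company.get("organization_num_employees_ranges")
    )
    return not (has_role and has_scope)
```

"Series B+" has no matching filter in this list, so one option is to check it later against the funding data from company enrichment.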

## Step 2 — Search for Companies

Use `mcp__claude_ai_Apollo_MCP__apollo_mixed_companies_search` with the company filters:
- `q_organization_keyword_tags` for industry/vertical
- `organization_num_employees_ranges` for size
- `organization_locations` for geography
- `q_organization_domains_list` for specific domains, if the ICP names any
- `per_page` set to 25
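
A rough sketch of assembling the search arguments from the Step 1 company filters, assuming the tool takes a flat set of named arguments and that unset filters should be omitted rather than sent empty. `company_search_args` is a hypothetical helper.

```python
# Company filter names from Step 1.
COMPANY_FILTER_KEYS = (
    "q_organization_keyword_tags",
    "organization_num_employees_ranges",
    "organization_locations",
    "q_organization_domains_list",
)


def company_search_args(filters: dict, per_page: int = 25) -> dict:
    """Hypothetical helper: keep non-empty company filters and set the page size."""
    # Assumption: empty filters are dropped instead of being passed as empty lists.
    args = {key: filters[key] for key in COMPANY_FILTER_KEYS if filters.get(key)}
    args["per_page"] = per_page
    return args


# "heads of marketing at e-commerce companies in Europe" gives no company size.
args = company_search_args({
    "q_organization_keyword_tags": ["e-commerce"],
    "organization_num_employees_ranges": [],
    "organization_locations": ["Europe"],
})
```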

## Step 3 — Enrich Top Companies

Use `mcp__claude_ai_Apollo_MCP__apollo_organizations_bulk_enrich` with the domains of the top 10 companies from Step 2. The response includes revenue, funding, headcount, and other firmographic data to help rank the companies.

## Step 4 — Find Decision Makers

Use `mcp__claude_ai_Apollo_MCP__apollo_mixed_people_api_search` with:
- `person_titles` and `person_seniorities` from the ICP, plus `person_locations` if the ICP specifies them
- `q_organization_domains_list` scoped to the enriched company domains
- `per_page` set to 25
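
A minimal sketch of scoping the people search to the enriched companies, using the person filter names from Step 1. `people_search_args` is a hypothetical helper, and rejecting an empty domain list is an assumed safeguard rather than documented tool behavior.

```python
# Person filter names from Step 1.
PERSON_FILTER_KEYS = ("person_titles", "person_seniorities", "person_locations")


def people_search_args(filters: dict, domains: list, per_page: int = 25) -> dict:
    """Hypothetical helper: combine person filters with the enriched company domains."""
    if not domains:
        # Assumed safeguard: without domains the search would not be scoped to the target companies.
        raise ValueError("no enriched company domains to search")
    args = {key: filters[key] for key in PERSON_FILTER_KEYS if filters.get(key)}
    args["q_organization_domains_list"] = list(domains)
    args["per_page"] = per_page
    return args
```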

## Step 5 — Enrich Top Leads

> **Credit warning**: Tell the user exactly how many credits will be consumed before proceeding.

Use `mcp__claude_ai_Apollo_MCP__apollo_people_bulk_match` to enrich up to 10 leads per call with:
- `first_name`, `last_name`, `domain` for each person
- `reveal_personal_emails` set to `true`

If there are more than 10 leads, split them into batches of up to 10 and make one call per batch.
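
A sketch of the batching and the credit warning. Both helpers are hypothetical, and `credits_per_lead` has no default because the real cost is not specified here and should be confirmed for the account.

```python
def bulk_match_batches(leads: list, batch_size: int = 10) -> list:
    """Hypothetical helper: build one list of per-person fields per enrichment call."""
    batches = []
    for start in range(0, len(leads), batch_size):
        chunk = leads[start:start + batch_size]
        batches.append([
            {key: lead[key] for key in ("first_name", "last_name", "domain")}
            for lead in chunk
        ])
    return batches


def credit_warning(leads: list, credits_per_lead: int) -> str:
    """Hypothetical helper: build the warning from the lead count and the cost you pass in."""
    total = len(leads) * credits_per_lead
    return f"Enriching {len(leads)} leads will consume {total} credits."
```

With the default batch size, 23 leads become three calls of 10, 10, and 3, each with `reveal_personal_emails` set to `true`.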

## Step 6 — Present the Lead Table

Show results in a ranked table:

### Leads matching: [ICP Summary]

| # | Name | Title | Company | Employees | Revenue | Email | Phone | ICP Fit |
|---|---|---|---|---|---|---|---|---|

**ICP Fit** scoring:
- **Strong**: all 4 criteria match (title, seniority, company size, and industry)
- **Good**: 3 of 4 criteria match
- **Partial**: 2 of 4 criteria match

**Summary**: Found X leads across Y companies. Z credits consumed.
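
The ICP Fit rules above can be sketched as a count of matched criteria. The `matches` field and the helper names are hypothetical, and leads that match fewer than 2 criteria get no label, since the scale defines none for them.

```python
CRITERIA = ("title", "seniority", "company_size", "industry")
FIT_LABELS = {4: "Strong", 3: "Good", 2: "Partial"}


def match_count(lead: dict) -> int:
    """Count matched criteria; assumes lead["matches"] maps criterion name to a bool."""
    return sum(bool(lead["matches"].get(name)) for name in CRITERIA)


def rank_leads(leads: list) -> list:
    """Hypothetical helper: label each lead and order the list by fit, best first."""
    # sorted() is stable, so leads with equal fit keep their original order.
    ranked = sorted(leads, key=match_count, reverse=True)
    return [{**lead, "icp_fit": FIT_LABELS.get(match_count(lead))} for lead in ranked]
```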

## Step 7 — Offer Next Actions

Ask the user which action to take next:

1. **Save all to Apollo**: Create a contact for each lead via `mcp__claude_ai_Apollo_MCP__apollo_contacts_create` with `run_dedupe: true`
2. **Load into a sequence**: Ask which sequence to use, then run the sequence-load flow for these contacts
3. **Deep-dive a company**: Run `/apollo:company-intel` on any company from the list
4. **Refine the search**: Adjust the filters and re-run
5. **Export**: Format the leads as a CSV-style table for easy copy-paste
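
For the export option, a minimal sketch that reuses the Step 6 columns, assuming each lead is a dict keyed by those column names and already in ranked order. `leads_to_csv` is a hypothetical helper.

```python
import csv
import io

# Column headers from the Step 6 lead table.
COLUMNS = ["#", "Name", "Title", "Company", "Employees",
           "Revenue", "Email", "Phone", "ICP Fit"]


def leads_to_csv(leads: list) -> str:
    """Hypothetical helper: render ranked leads as CSV text with a header row."""
    buffer = io.StringIO()
    # Missing fields become empty cells; keys outside COLUMNS are ignored.
    writer = csv.DictWriter(buffer, fieldnames=COLUMNS, restval="",
                            extrasaction="ignore", lineterminator="\n")
    writer.writeheader()
    for rank, lead in enumerate(leads, start=1):
        writer.writerow({**lead, "#": rank})
    return buffer.getvalue()
```

Using the `csv` module rather than joining on commas keeps values such as `Example, Inc.` quoted as a single cell.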
