---
name: sequence-load
description: "Find leads matching criteria and bulk-add them to an Apollo outreach sequence. Handles enrichment, contact creation, deduplication, and enrollment in one flow."
user-invocable: true
argument-hint: "[targeting criteria + sequence name]"
---

# Sequence Load

Find leads, enrich them, and load them into an outreach sequence as contacts, end to end. The user provides targeting criteria and a sequence name via "$ARGUMENTS".

## Examples

- `/apollo:sequence-load add 20 VP Sales at SaaS companies to my "Q1 Outbound" sequence`
- `/apollo:sequence-load SDR managers at fintech startups → Cold Outreach v2`
- `/apollo:sequence-load list sequences` (shows all available sequences)
- `/apollo:sequence-load directors of engineering, 500+ employees, US → Demo Follow-up`
- `/apollo:sequence-load reload 15 more leads into "Enterprise Pipeline"`

## Step 1 — Parse Input

From "$ARGUMENTS", extract:

**Targeting criteria:**
- Job titles → `person_titles`
- Seniority levels → `person_seniorities`
- Industry keywords → `q_organization_keyword_tags`
- Company size → `organization_num_employees_ranges`
- Locations → `person_locations` or `organization_locations`

**Sequence info:**
- Sequence name (text after "to", "into", or "→")
- Volume (how many contacts to add; default: 10)

If the user just says "list sequences", skip to Step 2 and show all available sequences.
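
A minimal sketch of extracting the sequence info, to show where the name and volume come from in the example inputs. The helper `parse_sequence_info` and its return keys are hypothetical, and two heuristics are assumptions: a quoted string wins as the sequence name, and a number counts as the volume only when it follows "add", "load", or "reload".

```python
import re

DEFAULT_VOLUME = 10


def parse_sequence_info(arguments: str) -> dict:
    """Hypothetical helper: pull the sequence name and volume out of $ARGUMENTS."""
    text = arguments.strip()
    if text.lower() == "list sequences":
        return {"list_only": True, "sequence_name": None, "volume": None}

    # Assumption: a double-quoted string is the sequence name.
    quoted = re.search(r'"([^"]+)"', text)
    if quoted:
        name = quoted.group(1)
    else:
        # Otherwise take the text after the last "to", "into", or arrow.
        parts = re.split(r"→|\binto\b|\bto\b", text, flags=re.IGNORECASE)
        name = parts[-1].strip() if len(parts) > 1 else None

    # Assumption: only a number right after add/load/reload is the volume.
    count = re.search(r"\b(?:add|load|reload)\s+(\d+)\b", text, flags=re.IGNORECASE)
    volume = int(count.group(1)) if count else DEFAULT_VOLUME
    return {"list_only": False, "sequence_name": name, "volume": volume}
```

Tying the volume to a verb keeps a company size such as "500+ employees" from being read as the contact count.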

## Step 2 — Find the Sequence

Use `mcp__claude_ai_Apollo_MCP__apollo_emailer_campaigns_search` to find the target sequence:
- Set `q_name` to the sequence name from input

If the search returns exactly one match, use it. If it returns no match or more than one:
- Show all available sequences in a table: | Name | ID | Status |
- Ask the user to pick one

## Step 3 — Get Email Account

Use `mcp__claude_ai_Apollo_MCP__apollo_email_accounts_index` to list linked email accounts.

- If there is one account → use it automatically
- If there are multiple → show them and ask which one to send from

## Step 4 — Find Matching People

Use `mcp__claude_ai_Apollo_MCP__apollo_mixed_people_api_search` with the targeting criteria.
- Set `per_page` to the requested volume (or 10 by default)
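
One way to assemble the search arguments from the Step 1 mapping is sketched here. The parameter names on the right come from Step 1; the helper `build_search_params`, the short keys on the left, and passing each criterion as a list are assumptions.

```python
# Hypothetical short keys (left) mapped to the tool parameters from Step 1 (right).
CRITERIA_TO_PARAM = {
    "titles": "person_titles",
    "seniorities": "person_seniorities",
    "industries": "q_organization_keyword_tags",
    "company_sizes": "organization_num_employees_ranges",
    "person_locations": "person_locations",
    "company_locations": "organization_locations",
}


def build_search_params(criteria: dict, volume=None) -> dict:
    """Hypothetical helper: build arguments for the people search tool."""
    # Leave out criteria the user did not give, rather than sending empty lists.
    params = {
        param: criteria[key]
        for key, param in CRITERIA_TO_PARAM.items()
        if criteria.get(key)
    }
    params["per_page"] = volume if volume is not None else 10
    return params


# "20 VP Sales at SaaS companies" (assumption: values are passed as lists)
example = build_search_params({"titles": ["VP Sales"], "industries": ["SaaS"]}, volume=20)
```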

Present the candidates in a preview table:

| # | Name | Title | Company | Location |
|---|---|---|---|---|

Ask: **"Add these [N] contacts to [Sequence Name]? This will consume [N] Apollo credits for enrichment."**

Wait for confirmation before proceeding.
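
The preview table and confirmation question might be rendered like this. The helper `render_preview` is hypothetical, and the `name`, `title`, `company`, and `location` keys are assumptions standing in for whatever fields the search returns.

```python
def render_preview(people: list, sequence_name: str) -> str:
    """Hypothetical helper: build the preview table plus the confirmation question."""
    rows = ["| # | Name | Title | Company | Location |", "|---|---|---|---|---|"]
    for i, p in enumerate(people, start=1):
        # Assumption: these keys exist on each result; missing ones render blank.
        cells = [p.get(k, "") for k in ("name", "title", "company", "location")]
        rows.append(f"| {i} | " + " | ".join(cells) + " |")

    n = len(people)  # Count the people actually found, not the volume requested.
    question = (
        f"Add these {n} contacts to {sequence_name}? "
        f"This will consume {n} Apollo credits for enrichment."
    )
    return "\n".join(rows) + "\n\n" + question
```

Deriving [N] from the result list keeps the credit estimate accurate when the search returns fewer people than requested.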

## Step 5 — Enrich and Create Contacts

For the approved leads:

1. **Enrich** — Use `mcp__claude_ai_Apollo_MCP__apollo_people_bulk_match` (batch up to 10 per call) with:
   - `first_name`, `last_name`, `domain` for each person
   - `reveal_personal_emails` set to `true`

2. **Create contacts** — For each enriched person, use `mcp__claude_ai_Apollo_MCP__apollo_contacts_create` with:
   - `first_name`, `last_name`, `email`, `title`, `organization_name`
   - `direct_phone` or `mobile_phone` if available
   - `run_dedupe` set to `true`

Collect the contact ID returned by each create call; Step 6 needs the full list.
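
The batching and payload shapes for this step can be sketched as follows. The field names come from the two items above; the helpers `build_match_batches` and `build_contact_payload` are hypothetical.

```python
BATCH_SIZE = 10  # Maximum people per bulk-match call.


def build_match_batches(leads: list) -> list:
    """Hypothetical helper: split leads into enrichment batches of at most 10."""
    batches = []
    for start in range(0, len(leads), BATCH_SIZE):
        chunk = leads[start:start + BATCH_SIZE]
        # Send each batch in one call, with reveal_personal_emails set to true.
        batches.append([
            {k: lead[k] for k in ("first_name", "last_name", "domain")}
            for lead in chunk
        ])
    return batches


def build_contact_payload(person: dict):
    """Hypothetical helper: build create-contact arguments."""
    fields = ("first_name", "last_name", "email", "title", "organization_name")
    payload = {k: person.get(k) for k in fields}
    # Copy phone numbers only when enrichment returned them.
    for phone in ("direct_phone", "mobile_phone"):
        if person.get(phone):
            payload[phone] = person[phone]
    payload["run_dedupe"] = True
    return payload
```

For example, 23 approved leads would be enriched in three calls of 10, 10, and 3.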

## Step 6 — Add to Sequence

Use `mcp__claude_ai_Apollo_MCP__apollo_emailer_campaigns_add_contact_ids` with:
- `id`: the sequence ID
- `emailer_campaign_id`: same sequence ID
- `contact_ids`: array of created contact IDs
- `send_email_from_email_account_id`: the chosen email account ID
- `sequence_active_in_other_campaigns`: `false` (safe default)
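
A minimal sketch of the enrollment arguments listed above. The helper `build_enrollment_payload` is hypothetical.

```python
def build_enrollment_payload(sequence_id: str, contact_ids: list, account_id: str) -> dict:
    """Hypothetical helper: build arguments for adding contacts to a sequence."""
    return {
        "id": sequence_id,
        "emailer_campaign_id": sequence_id,  # Same value as "id".
        "contact_ids": contact_ids,
        "send_email_from_email_account_id": account_id,
        "sequence_active_in_other_campaigns": False,
    }
```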

## Step 7 — Confirm Enrollment

Show a summary:

---

**Sequence loaded successfully**

| Field | Value |
|---|---|
| Sequence | [Name] |
| Contacts added | [count] |
| Sending from | [email address] |
| Credits used | [count] |

**Contacts enrolled:**

| Name | Title | Company | Email |
|---|---|---|---|

---
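
The summary template could be filled in roughly like this. The helper `render_summary` and the per-contact keys are hypothetical, and counting one credit per enriched lead is an assumption carried over from the Step 4 prompt.

```python
def render_summary(sequence: str, sender: str, enrolled: list, enriched_count: int) -> str:
    """Hypothetical helper: fill in the enrollment summary template."""
    lines = [
        "**Sequence loaded successfully**",
        "",
        "| Field | Value |",
        "|---|---|",
        f"| Sequence | {sequence} |",
        f"| Contacts added | {len(enrolled)} |",
        f"| Sending from | {sender} |",
        f"| Credits used | {enriched_count} |",  # Assumption: one credit per enriched lead.
        "",
        "**Contacts enrolled:**",
        "",
        "| Name | Title | Company | Email |",
        "|---|---|---|---|",
    ]
    # Assumption: each enrolled contact exposes these four keys.
    for c in enrolled:
        lines.append(f"| {c['name']} | {c['title']} | {c['company']} | {c['email']} |")
    return "\n".join(lines)
```

The two counts are passed separately because they can differ, for instance when an enriched lead is not enrolled.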

## Step 8 — Offer Next Actions

Ask the user which of these to do next:

1. **Load more**: Find and add another batch of leads
2. **Review sequence**: Show sequence details and all enrolled contacts
3. **Remove a contact**: Use `mcp__claude_ai_Apollo_MCP__apollo_emailer_campaigns_remove_or_stop_contact_ids` to remove specific contacts
4. **Pause a contact**: Re-add the contact to the sequence with `status: "paused"` and an `auto_unpause_at` date
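
A rough sketch of the pause option, assuming "re-add" means calling the Step 6 tool again with two extra arguments. The helper `build_pause_payload` is hypothetical.

```python
def build_pause_payload(sequence_id: str, contact_id: str, account_id: str,
                        resume_on: str) -> dict:
    """Hypothetical helper: re-add one contact in a paused state."""
    return {
        # Assumption: the Step 6 arguments are reused for the re-add.
        "id": sequence_id,
        "emailer_campaign_id": sequence_id,
        "contact_ids": [contact_id],
        "send_email_from_email_account_id": account_id,
        "sequence_active_in_other_campaigns": False,
        "status": "paused",
        "auto_unpause_at": resume_on,
    }
```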
